# Database Migrations

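This directory contains SQL migration files for evolving the email database schema. All paths in the commands below are relative to the project root (the directory that contains `database/`), so run them from there.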

## Running Migrations

### Option 1: Manual Migration (SQLite CLI)

```bash
sqlite3 database/emails.db < database/migrations/add-imap-uid.sql
```

### Option 2: Using Bun

```bash
bun run -e "
import { Database } from 'bun:sqlite';
import { readFileSync } from 'fs';

const db = new Database('database/emails.db');
const migration = readFileSync('database/migrations/add-imap-uid.sql', 'utf-8');
db.exec(migration);
console.log('Migration complete!');
"
```

### Option 3: Programmatic (TypeScript)

```typescript
import { Database } from "bun:sqlite";
import { readFileSync } from "fs";

const db = new Database("database/emails.db");
const migration = readFileSync("database/migrations/add-imap-uid.sql", "utf-8");
db.exec(migration); // Execute the SQL statements in the migration file
db.close();
console.log("Migration complete!");
```
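
None of the three options checks whether the migration has already run, and SQLite's `ALTER TABLE ... ADD COLUMN` fails with a duplicate column error if the column exists. A minimal sketch of a guarded runner follows, assuming the migration file adds a column and has no `BEGIN`/`COMMIT` of its own. `MigrationDb` and `applyColumnMigration` are hypothetical names, not part of this project.

```typescript
// Hypothetical: the small subset of a SQLite connection this sketch needs.
interface MigrationDb {
  exec(sql: string): unknown;
  query(sql: string): { all(): unknown[] };
}

// Hypothetical helper: applies `sql` only if `table` lacks `column`.
// Returns true if the migration ran, false if it was skipped.
function applyColumnMigration(
  db: MigrationDb,
  table: string,
  column: string,
  sql: string,
): boolean {
  // `table` is interpolated, so it must be a trusted identifier.
  const columns = db.query(`PRAGMA table_info(${table})`).all() as { name: string }[];
  if (columns.some((c) => c.name === column)) {
    return false;
  }

  // Assumption: `sql` does not open or close its own transaction.
  db.exec("BEGIN");
  try {
    db.exec(sql);
    db.exec("COMMIT");
  } catch (err) {
    db.exec("ROLLBACK"); // Undo any statements that ran before the failure
    throw err;
  }
  return true;
}
```

In the Option 3 script, `applyColumnMigration(db, "emails", "imap_uid", migration)` could stand in for `db.exec(migration)`. The transaction means a failure partway through the file should leave the schema unchanged.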

## Available Migrations

### add-imap-uid.sql
- **Date**: 2025-10-28
- **Description**: Adds an `imap_uid` column to the `emails` table for storing IMAP server UIDs
- **Purpose**: Enables direct IMAP operations (star, archive, mark as read) without first searching the mailbox for the message
- **Impact**: Existing emails will have `NULL` for `imap_uid`; new emails will have UIDs
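
The sketch below illustrates why a stored UID helps: a row with `imap_uid` can be flagged with a single IMAP `UID STORE` command, while a row with `NULL` needs a search first. It is not the project's IMAP client. The `message_id` column, the `Message-ID` search fallback, the use of `\Flagged` for starring, and the names `EmailRow` and `nextImapCommand` are all assumptions.

```typescript
// Hypothetical row shape; `message_id` is an assumed column.
interface EmailRow {
  imap_uid: number | null;
  message_id: string;
}

// \Seen marks a message as read; \Flagged is assumed to represent a star.
type ImapFlag = "\\Seen" | "\\Flagged";

// Hypothetical helper: returns the next command to send (without the IMAP tag).
function nextImapCommand(email: EmailRow, flag: ImapFlag): string {
  if (email.imap_uid !== null) {
    // UID known: set the flag directly.
    return `UID STORE ${email.imap_uid} +FLAGS (${flag})`;
  }
  // UID unknown: look it up first. Escape \ and " for an IMAP quoted string.
  const quoted = email.message_id.replace(/[\\"]/g, "\\$&");
  return `UID SEARCH HEADER Message-ID "${quoted}"`;
}

console.log(nextImapCommand({ imap_uid: 4821, message_id: "<a@example.com>" }, "\\Seen"));
// UID STORE 4821 +FLAGS (\Seen)
console.log(nextImapCommand({ imap_uid: null, message_id: "<a@example.com>" }, "\\Seen"));
// UID SEARCH HEADER Message-ID "<a@example.com>"
```

An IMAP UID identifies a message only within one mailbox and one `UIDVALIDITY` value, so the sketch also assumes the matching mailbox is already selected.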

## Migration Notes

- Migrations are **additive**: they don't delete data
- Existing emails will have `NULL` for `imap_uid`
- Emails synced after the migration will have `imap_uid` populated
- The index on `imap_uid` lets IMAP operations look up an email by UID without scanning the whole `emails` table
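
The notes above can be spot-checked after migrating. This is a minimal sketch that counts rows still missing a UID and asks SQLite's planner whether a UID lookup uses an index. It assumes the index can serve an equality filter on `imap_uid` alone; `ReadableDb`, `MigrationReport`, and `checkImapUidMigration` are hypothetical names.

```typescript
// Hypothetical: the read-only subset of a SQLite connection this sketch needs.
interface ReadableDb {
  query(sql: string): { all(): unknown[] };
}

// Hypothetical summary of the post-migration state.
interface MigrationReport {
  total: number;
  missingUid: number;
  usesIndex: boolean;
}

function checkImapUidMigration(db: ReadableDb): MigrationReport {
  // COUNT(imap_uid) skips NULLs, so the difference is the rows without a UID.
  const [counts] = db
    .query("SELECT COUNT(*) AS total, COUNT(imap_uid) AS withUid FROM emails")
    .all() as { total: number; withUid: number }[];

  // Each plan row describes one step in its `detail` column.
  const plan = db
    .query("EXPLAIN QUERY PLAN SELECT * FROM emails WHERE imap_uid = 1")
    .all() as { detail: string }[];

  return {
    total: counts.total,
    missingUid: counts.total - counts.withUid,
    usesIndex: plan.some((step) => /USING (COVERING )?INDEX/.test(step.detail)),
  };
}
```

Called as `checkImapUidMigration(db)` with an open `bun:sqlite` database right after the migration, `missingUid` should equal `total`. The wording of `EXPLAIN QUERY PLAN` output can change between SQLite versions, so `usesIndex` suits a manual check better than an automated one.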
